# inbound/ — incoming legal correspondence

This folder holds triage and response work for anything arriving from the outside world: demand letters received, subpoenas served on the company, regulator inquiries, preservation demands, cease-and-desist letters aimed at us.

It is separate from `demand-letters/` (outbound) and `matters/` (tracked portfolio) because inbound items have their own workflow: read → triage → decide → respond (or escalate to a matter). Not everything that comes in becomes a tracked matter.

## Layout

```
inbound/
├── _README.md
└── [slug]/
    ├── incoming.pdf              # or .eml / .docx — the original (or link/pointer)
    ├── triage.md                 # analysis: scope, merit, options, recommendation
    └── response-v1.docx          # drafted response, if we respond (v2, v3 as iterated)
```
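
Because response drafts are versioned by filename, the next draft name can be derived from what is already in the item's folder. Below is a minimal sketch, assuming every draft is named exactly `response-v<N>.docx`; `next_response_path` is a hypothetical helper, not part of the existing skills.

```python
import re
from pathlib import Path


def next_response_path(item_dir: Path) -> Path:
    """Hypothetical helper: path for the next response draft in inbound/[slug]/."""
    # Assumption: drafts are always named response-v<N>.docx.
    pattern = re.compile(r"response-v(\d+)\.docx")
    versions = [
        int(match.group(1))
        for path in item_dir.glob("response-v*.docx")
        if (match := pattern.fullmatch(path.name))
    ]
    # With no drafts yet, the highest version counts as 0, so the first draft is v1.
    return item_dir / f"response-v{max(versions, default=0) + 1}.docx"
```

Comparing versions as integers keeps `v10` after `v9`, which a plain filename sort would get wrong.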

## Slug conventions

Name each item's folder `[type]-[sender-short]-[yyyy-mm]`. Examples:

- `demand-rec-acme-2026-04` (demand letter received)
- `subpoena-smith-v-us-2026-04` (third-party subpoena)
- `regulator-ftc-inquiry-2026-04` (regulator inquiry)
- `preservation-vendor-2026-04` (preservation letter received)
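
The convention can be sketched as a small function. `make_slug` is a hypothetical name, and in it spaces and punctuation collapse to single hyphens.

```python
import re
from datetime import date


def make_slug(item_type: str, sender_short: str, when: date) -> str:
    """Hypothetical helper: build [type]-[sender-short]-[yyyy-mm]."""

    def clean(part: str) -> str:
        # Lowercase, with each run of other characters becoming one hyphen.
        return re.sub(r"[^a-z0-9]+", "-", part.lower()).strip("-")

    return f"{clean(item_type)}-{clean(sender_short)}-{when:%Y-%m}"


print(make_slug("demand-rec", "Acme", date(2026, 4, 14)))      # demand-rec-acme-2026-04
print(make_slug("subpoena", "Smith v. US", date(2026, 4, 2)))  # subpoena-smith-v-us-2026-04
```

Two items of the same type from the same sender in the same month produce the same slug, so check for an existing folder before creating one.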

## Workflow

| Type | Command | Outputs |
|---|---|---|
| Demand letter received | `/litigation-legal:demand-received [path]` | `triage.md` + optional response draft |
| Subpoena served | `/litigation-legal:subpoena-triage [path]` | `triage.md` + objections memo |
| Regulator inquiry | *future skill* | |

Each triage cross-checks `matters/_log.yaml` for related matters (same counterparty, overlapping subject). If a related matter exists, the triage flags it and offers to add this as a related_matter entry. If this inbound item should itself become a tracked matter, the triage hands off to `/matter-intake` with fields pre-populated.
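
A minimal sketch of the counterparty part of that cross-check, assuming `matters/_log.yaml` has already been parsed into a list of dicts. The keys `id` and `counterparty` are fields of a `_log.yaml` row; the function `find_related` and the sample entries are hypothetical.

```python
def find_related(item: dict, matters: list[dict]) -> list[tuple[str, list[str]]]:
    """Hypothetical helper: return (matter id, reasons) for each possible match."""
    # Rows in _log.yaml carry "id" and "counterparty" keys.
    counterparty = item["counterparty"].casefold()

    related = []
    for matter in matters:
        reasons = []
        if matter["counterparty"].casefold() == counterparty:
            reasons.append("same counterparty")
        if reasons:
            related.append((matter["id"], reasons))
    return related


# Hypothetical sample data, not real matters.
matters = [
    {"id": "acme-supply", "counterparty": "Acme"},
    {"id": "vendor-nda", "counterparty": "Vendor"},
]
item = {"counterparty": "ACME"}
print(find_related(item, matters))  # [('acme-supply', ['same counterparty'])]
```

Exact matching misses name variants such as "Acme" versus "Acme Corp.", and this sketch does not check for overlapping subject, so an empty result does not prove that no related matter exists.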

## Relationship to matters

- Inbound + related to existing matter → link via `related_matters` field in `_log.yaml`; file stays in `inbound/`.
- Inbound + should become a matter → create matter; `matter.md` cross-links back to `inbound/[slug]/`.
- Inbound + handled and closed (no matter needed) → stays in `inbound/` as a record.

## Relationship to outbound

If the response to an inbound demand is itself an outbound demand (a counter-demand), the triage hands off to `/demand-intake` with fields pre-populated. The outbound demand lives in `demand-letters/`, with a cross-link back to the originating `inbound/[slug]/` folder.
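
One way to write that cross-link is as a relative Markdown link. This sketch assumes that `demand-letters/` and `inbound/` are sibling folders and that each outbound demand has its own subfolder; `backlink` and the outbound folder name in the example are hypothetical.

```python
import posixpath


def backlink(from_dir: str, inbound_slug: str) -> str:
    """Hypothetical helper: Markdown link from from_dir to inbound/[slug]/."""
    # Assumption: from_dir is relative to the folder that also contains inbound/.
    target = posixpath.relpath(f"inbound/{inbound_slug}", start=from_dir)
    return f"[{inbound_slug}]({target}/)"


# Hypothetical outbound folder name.
print(backlink("demand-letters/acme-counter", "demand-rec-acme-2026-04"))
# [demand-rec-acme-2026-04](../../inbound/demand-rec-acme-2026-04/)
```

A relative link keeps working wherever the parent folder is checked out, as long as the two folders stay siblings.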
